# Company Profile

*Shared by all Claude for Legal plugins. The first plugin you set up writes this file; the rest read it.
To update it, edit it directly or re-run any plugin's `/cold-start-interview`.*

**Practice setting:** [Solo/small firm | Midsize/large firm | In-house | Government/legal aid/clinic]
**Name:** [Company or firm name]
**Industry:** [What the company does / the firm's primary practice areas]
**What we sell / deliver:** [Products or services and who they go to, or "N/A, law firm"]
**Size:** [Number of employees, number of lawyers, or other relevant headcount]

## Geographic and regulatory footprint

**Jurisdictions we operate in:** [e.g., US (CA, NY, TX), UK, EU (DE, FR), AU, SG]
**Primary jurisdiction:** [Where the bulk of work happens]
**Regulators we're subject to:** [Only those that apply, e.g., SEC, FTC, ICO, EDPB, ASIC, OAIC]
**Open regulatory matters:** [List each open matter, or "none"]

## Risk posture

**Overall risk appetite:** [Conservative | Middle | Aggressive]
**What keeps us up at night:** [The event that would make for a very bad day]
**The question leadership always asks:** [The recurring question, or "not known yet"]

## Key people

**GC / Head of Legal:** [Name]
**Escalation chain:** [Name → Name → Name, or "set per plugin"]

---

*Per-plugin practice profiles (playbooks, review frameworks, house style, matter workspaces) live alongside this file, each in its plugin's folder. This file holds the facts that stay true no matter which plugin you're using.*
