# Dashboard Template

*Referenced by the Dashboard offer guardrail. Keep dashboards simple and consistent: the value is speed of comprehension, not visual polish.*

## Structure (top to bottom)

1. **Title and metadata.** What this is, when it was generated, what it covers. One line.
2. **Summary stats.** The counts that matter, color-coded. "40 findings: 🔴 3 blocking · 🟠 8 high · 🟡 15 medium · 🟢 14 low — 6 due this week." This is the most valuable line. Make it scannable.
3. **The reviewer note.** Same one-block format as any other output: sources, scope, flags, and what to check before relying on it. Dashboards don't skip the safety metadata.
4. **Chart(s).** One, or two at most. Pick the type that shows the shape of the data:
   - **Risk distribution** (bar): counts by severity. Use for findings, issues, flags.
   - **Category breakdown** (pie or stacked bar): counts by type. Use for OSS licenses, contract types, matter categories.
   - **Timeline** (simplified Gantt or sorted table): dates in order. Use for renewal registers, deadline trackers, closing checklists.
   - Never more than two. A dashboard with five charts is a report, and reports are harder to read than the table.
5. **The table.** Sortable, filterable, color-coded by severity/status. Use the columns from the original output, trimmed to what fits on one screen. Put any "details" or "notes" column last, since it's the one that gets truncated.
6. **The decision tree.** The same "What next?" options as the text output.
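
The structure above can be sketched as two small helpers: one builds the summary stat line, the other fixes the section order and enforces the two-chart cap and the mandatory reviewer note. This is a minimal sketch, not a required implementation. The function names, the `"severity"` key, and the `<section>` wrappers are all assumptions.

```python
from collections import Counter

# Severity names and markers follow the sample summary line.
SEVERITIES = [("blocking", "🔴"), ("high", "🟠"), ("medium", "🟡"), ("low", "🟢")]
MAX_CHARTS = 2


def summary_line(findings, due_this_week):
    """Hypothetical helper: build the one-line summary of counts by severity."""
    # Assumption: each finding is a dict with a "severity" key.
    counts = Counter(finding["severity"] for finding in findings)
    parts = " · ".join(f"{dot} {counts[name]} {name}" for name, dot in SEVERITIES)
    return f"{len(findings)} findings: {parts} — {due_this_week} due this week"


def assemble(title, summary, reviewer_note, charts, table, decision_tree):
    """Hypothetical helper: join HTML fragments in the fixed top-to-bottom order."""
    # Assumption: every fragment is already rendered and already HTML-escaped.
    if len(charts) > MAX_CHARTS:
        raise ValueError("a dashboard carries at most two charts")
    if not reviewer_note.strip():
        raise ValueError("the reviewer note is required")
    sections = [title, summary, reviewer_note, *charts, table, decision_tree]
    return "\n".join(f"<section>{section}</section>" for section in sections)
```

Raising an error, rather than silently dropping a third chart or accepting an empty note, makes a broken dashboard fail before anyone reads it.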

## Rendering by surface

- **Cowork / Claude Desktop:** HTML artifact. Self-contained, single file, inline CSS. No external dependencies, no CDN, no npm. Tables: HTML `<table>` with `data-sort` attributes and a small inline JS sorter. Charts: inline SVG, or Unicode block characters for bar charts. Keep the JS minimal: sorting and filtering, nothing else.
- **Claude Code:** Write the same HTML file to the plugin's outputs folder (`~/.claude/plugins/config/claude-for-legal/<plugin>/outputs/dashboard-<topic>-<date>.html`) and tell the user how to open it: `open <path>` on macOS, or "open in your browser" elsewhere. Also produce a markdown version with Unicode block charts for the summary stats, so the user can see the shape without leaving the terminal.
- **Excel (optional, where it fits):** Use for `tabular-review`, `renewal-tracker`, `entity-compliance`, and anything the user will take into a meeting or share with a non-technical stakeholder. Follow the existing Excel output spec and apply the formula-injection defense.
- **Escape untrusted input (every dashboard, every time).** Every value that came from outside this session must be HTML-escaped before it lands in the document. That covers OSS package/license fields from third-party manifests, counterparty contract text, diligence findings, vendor names, matter descriptions, and any string supplied by a user or a virtual data room (VDR).
  - Escape `&`, `<`, `>`, `"`, `'` into entities when writing into table cells, summary lines, chart labels, and tooltip text.
  - In the inline JS sorter/filter, set cell text via `textContent`, never `innerHTML`.
  - Do not emit `<script>` blocks whose contents interpolate untrusted strings.
  - Do not render an untrusted URL into `href` or `src` without checking its scheme (`http:` / `https:` / `mailto:` only).

  This is the HTML-surface equivalent of the formula-injection defense on the Excel side: same threat (attacker-controlled cell content), different execution surface (browser JS instead of spreadsheet formula). A dashboard the reviewer opens in a browser is a trust boundary; treat it like one.
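
To make the escaping rules concrete, here is a minimal sketch that applies them while generating the HTML: a scheme allowlist for links, a table cell with a `data-sort` attribute, and an inline SVG bar chart with escaped labels and tooltips. It assumes the file is generated from Python; the names `safe_href`, `cell`, and `svg_bars`, and all pixel sizes, are hypothetical.

```python
from html import escape  # by default escapes &, <, >, ", and '
from urllib.parse import urlsplit

ALLOWED_SCHEMES = {"http", "https", "mailto"}


def safe_href(url):
    """Hypothetical helper: return an escaped URL if its scheme is allowed, else None."""
    url = url.strip()
    try:
        scheme = urlsplit(url).scheme  # lowercased; empty for relative URLs
    except ValueError:  # malformed input, such as an unclosed IPv6 bracket
        return None
    return escape(url) if scheme in ALLOWED_SCHEMES else None


def cell(text, sort_key=None, url=None):
    """Hypothetical helper: render one <td>; a rejected URL falls back to plain text."""
    label = escape(str(text))
    href = safe_href(url) if url else None
    body = f'<a href="{href}">{label}</a>' if href else label
    # The attribute value is untrusted too, so it gets the same escaping.
    key = escape(str(text if sort_key is None else sort_key))
    return f'<td data-sort="{key}">{body}</td>'


def svg_bars(rows, bar_width=200, row_height=20):
    """Hypothetical helper: render a list of (label, count) pairs as inline SVG bars."""
    # Assumption: counts are integers computed in-session; labels are untrusted.
    peak = max((count for _, count in rows), default=0) or 1
    shapes = []
    for i, (label, count) in enumerate(rows):
        y = i * row_height
        text = escape(f"{label}: {count}")
        width = bar_width * count // peak  # the largest count fills the bar area
        shapes.append(
            f'<rect y="{y}" width="{width}" height="{row_height - 4}" fill="gray">'
            f"<title>{text}</title></rect>"  # <title> supplies the hover tooltip
            f'<text x="{bar_width + 8}" y="{y + row_height - 8}">{text}</text>'
        )
    body = "".join(shapes)
    return f'<svg width="{bar_width * 2}" height="{len(rows) * row_height}">{body}</svg>'
```

Because each cell carries its own `data-sort` key, the inline sorter can reorder the existing `<tr>` nodes instead of rebuilding markup, so it never needs `innerHTML`. The allowlist rejects every scheme it doesn't name, so `javascript:`, `data:`, and relative URLs render as plain text.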

## Keep it boring

- **Color palette:** Red / orange / yellow / green for severity. Gray for neutral. Blue for status. Nothing else.
- **No animations, no frameworks, no external fonts.** A dashboard that breaks offline is a dashboard that breaks.
- **No clever layouts.** Title, summary, reviewer note, chart, table, decision tree. Top to bottom. Every dashboard looks the same so the reader knows where to look.
- **The markdown version matters.** Some users are in a terminal and won't open a browser. The summary stat line with Unicode bars (e.g., `🔴 ███ 3  🟠 ████████ 8  🟡 ███████████████ 15  🟢 ██████████████ 14`) gives them the shape.
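
The Unicode bar line can be produced with something like the sketch below. It draws one block per item, as in the sample line. The name `unicode_bars` is hypothetical, and scaling down past an assumed 20-character cap is an addition here, meant to keep large counts from producing very long bars.

```python
def unicode_bars(counts, max_width=20):
    """Hypothetical helper: render a list of (marker, count) pairs as one line of bars."""
    peak = max((count for _, count in counts), default=0)
    segments = []
    for marker, count in counts:
        if peak <= max_width:
            width = count  # one block per item
        elif count:
            # Assumption: scale to the cap, keeping at least one block visible.
            width = max(1, count * max_width // peak)
        else:
            width = 0
        # filter(None, ...) drops the empty bar when the count is zero.
        segments.append(" ".join(filter(None, [marker, "█" * width, str(count)])))
    return "  ".join(segments)


print(unicode_bars([("🔴", 3), ("🟠", 8), ("🟡", 15), ("🟢", 14)]))
```

The one-block minimum matters once scaling applies: a single blocking finding next to a hundred low ones should still show a bar.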
